# Changelog

## [1.0.2](https://github.com/anthropics/anthropic-sdk-csharp/compare/Foundry-v1.0.1...Foundry-v1.0.2) (2026-12-10)

### Bug Fixes

* **deps:** require System.Text.Json 10.0.16

  This version fixes CVE-2026-128145. An app that pins System.Text.Json, System.Text.Encodings.Web, or System.IO.Pipelines below 10.0.16 fails to build with error NU1605 (detected package downgrade) until the pin is raised. On .NET Framework, this also applies to Microsoft.Bcl.AsyncInterfaces.
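
A minimal sketch of the raised pins, assuming an SDK-style project that declares versions directly on `PackageReference` items (not through central package management) and that the 10.0.16 minimum is also the one that applies to Microsoft.Bcl.AsyncInterfaces:

```xml
<!-- Assumption: versions are pinned in the .csproj. Keep only the entries the app already pins. -->
<ItemGroup>
  <PackageReference Include="System.Text.Json" Version="10.0.16" />
  <PackageReference Include="System.Text.Encodings.Web" Version="10.0.16" />
  <PackageReference Include="System.IO.Pipelines" Version="10.0.16" />
</ItemGroup>

<!-- Only evaluated for .NET Framework targets. Assumption: same 10.0.16 minimum. -->
<ItemGroup Condition="'$(TargetFrameworkIdentifier)' == '.NETFramework'">
  <PackageReference Include="Microsoft.Bcl.AsyncInterfaces" Version="10.0.16" />
</ItemGroup>
```

If the app does not need a direct reference to one of these packages, removing the pin may also clear the error, since NuGet then resolves the version from the dependency graph.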

## [1.0.1](https://github.com/anthropics/anthropic-sdk-csharp/compare/Foundry-v1.0.0...Foundry-v1.0.1) (2026-12-07)

### Bug Fixes

* **deps:** require System.Text.Json 10.0.13

  An app that pins System.Text.Json below 10.0.13 fails to build with error NU1605 (detected package downgrade) until the pin is raised.

## [1.0.0](https://github.com/anthropics/anthropic-sdk-csharp/compare/Foundry-v0.8.0...Foundry-v1.0.0) (2026-10-21)

### ⚠ BREAKING CHANGES

* **api:** add support for new API version 2026-10-21

### Features

* **api:** add support for new API version 2026-10-21

## [0.8.0](https://github.com/anthropics/anthropic-sdk-csharp/compare/Foundry-v0.7.1...Foundry-v0.8.0) (2026-10-14)

### Features

* **client:** add native support for OpenTelemetry tracing

  To collect the SDK's spans, add the `com.anthropic.sdk.csharp*` source to your tracer provider. To disable tracing, initialize the client with `OpenTelemetry = false` or set the `ANTHROPIC_OPEN_TELEMETRY=false` environment variable. Learn more in the [documentation](https://platform.claude.com/docs/en/manage-claude/opentelemetry/sdk).
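
A minimal sketch of the tracer provider setup, assuming the app uses the OpenTelemetry .NET SDK (the `OpenTelemetry` and `OpenTelemetry.Exporter.Console` packages). The console exporter is only an illustrative choice; the source name is the only value taken from this release.

```csharp
using OpenTelemetry;
using OpenTelemetry.Trace;

// Assumption: OpenTelemetry and OpenTelemetry.Exporter.Console are referenced.
using var tracerProvider = Sdk.CreateTracerProviderBuilder()
    // The trailing * matches every activity source whose name starts with this prefix.
    .AddSource("com.anthropic.sdk.csharp*")
    // Illustrative exporter: writes finished spans to the console.
    .AddConsoleExporter()
    .Build();

// Create and call the Foundry client here, while tracerProvider is still in scope.
```

Keep the provider alive for the lifetime of the app, because it stops listening for spans once it is disposed.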

## 0.7.1 (2026-06-24)

Full Changelog: [Foundry-v0.7.0...Foundry-v0.7.1](https://github.com/anthropics/anthropic-sdk-csharp/compare/Foundry-v0.7.0...Foundry-v0.7.1)

### Bug Fixes

* **foundry:** suppress environment-resolved `ApiKey`/`AuthToken` in Foundry client ([#69](https://github.com/anthropics/anthropic-sdk-csharp/issues/69)) ([34f36b8](https://github.com/anthropics/anthropic-sdk-csharp/commit/34f36b86817dda0c478517a7c3cda6bd60b50bda))


### Chores

* **internal:** add lock file ([#63](https://github.com/anthropics/anthropic-sdk-csharp/issues/63)) ([6a75efb](https://github.com/anthropics/anthropic-sdk-csharp/commit/6a75efbe17fc5741cd809bcb6d4ce4514eb0fd37))

## 0.7.0 (2026-06-09)

Full Changelog: [Foundry-v0.6.0...Foundry-v0.7.0](https://github.com/anthropics/anthropic-sdk-csharp/compare/Foundry-v0.6.0...Foundry-v0.7.0)

### Features

* **api:** add support for claude-mythos-5 and claude-fable-5, including server-side fallbacks on refusal ([a9d68ed](https://github.com/anthropics/anthropic-sdk-csharp/commit/a9d68ed7e6b023429943e8f9662a7d45bc407890))
* **client:** add client-side fallbacks middleware for API providers that do not support server-side fallbacks ([a9d68ed](https://github.com/anthropics/anthropic-sdk-csharp/commit/a9d68ed7e6b023429943e8f9662a7d45bc407890))

## 0.6.0 (2026-05-05)

Full Changelog: [Foundry-v0.5.0...Foundry-v0.6.0](https://github.com/anthropics/anthropic-sdk-csharp/compare/Foundry-v0.5.0...Foundry-v0.6.0)

### Features

* **client:** add Workload Identity Federation, interactive OAuth, and auth profiles ([#832](https://github.com/anthropics/anthropic-sdk-csharp/issues/832)) ([cb1a18b](https://github.com/anthropics/anthropic-sdk-csharp/commit/cb1a18bd44f44838dd558ee5e74c40800f977703))


### Bug Fixes

* **client:** adjust credentials auth to be consistent with other SDKs ([#829](https://github.com/anthropics/anthropic-sdk-csharp/issues/829)) ([7dd7106](https://github.com/anthropics/anthropic-sdk-csharp/commit/7dd7106d73553e5768513d9aa3e8b3b523b789ee))

## 0.5.0 (2026-03-16)

Full Changelog: [Foundry-v0.4.2...Foundry-v0.5.0](https://github.com/anthropics/anthropic-sdk-csharp/compare/Foundry-v0.4.2...Foundry-v0.5.0)

### Features

* **tests:** update mock server ([775f7d1](https://github.com/anthropics/anthropic-sdk-csharp/commit/775f7d174fe5729675c7fe91d1c7bd9749e7c053))


### Bug Fixes

* **docs:** make XML comments valid ([#141](https://github.com/anthropics/anthropic-sdk-csharp/issues/141)) ([6251881](https://github.com/anthropics/anthropic-sdk-csharp/commit/62518812ab63e2ef7162e803167e821815160661))


### Chores

* **docs:** add undocumented parameters to README ([1d996bb](https://github.com/anthropics/anthropic-sdk-csharp/commit/1d996bb26dc18826832dc56ed44fb82669f1ee68))

## 0.4.2 (2026-02-05)

Full Changelog: [Foundry-v0.4.1...Foundry-v0.4.2](https://github.com/anthropics/anthropic-sdk-csharp/compare/Foundry-v0.4.1...Foundry-v0.4.2)

## 0.4.1 (2026-01-29)

Full Changelog: [Foundry-v0.4.0...Foundry-v0.4.1](https://github.com/anthropics/anthropic-sdk-csharp/compare/Foundry-v0.4.0...Foundry-v0.4.1)

### Chores

* **internal:** codegen related update ([fc997b8](https://github.com/anthropics/anthropic-sdk-csharp/commit/fc997b8829b7a6a89d9e52695a6f919a45f771ef))
* **internal:** codegen related update ([5e32bb5](https://github.com/anthropics/anthropic-sdk-csharp/commit/5e32bb5ed0488321c6809aab25c72a85a0296aa6))
* **internal:** version bump ([4e6f6dd](https://github.com/anthropics/anthropic-sdk-csharp/commit/4e6f6ddd0cfff4d301f7adf608256480e5d3703c))
* **readme:** remove beta warning now that we're in GA ([0738e65](https://github.com/anthropics/anthropic-sdk-csharp/commit/0738e6548fefbd207b016a3b05b45448ff71896e))
* **readme:** remove beta warning now that we're in GA ([7c4b745](https://github.com/anthropics/anthropic-sdk-csharp/commit/7c4b7457f7d32da04cf21865f8daff626901f286))

## 0.4.0 (2026-01-14)

Full Changelog: [Foundry-v0.3.0...Foundry-v0.4.0](https://github.com/anthropics/anthropic-sdk-csharp/compare/Foundry-v0.3.0...Foundry-v0.4.0)

### Features

* **client:** support `WithRawResponse` in Foundry client ([#92](https://github.com/anthropics/anthropic-sdk-csharp/issues/92)) ([39ffeb2](https://github.com/anthropics/anthropic-sdk-csharp/commit/39ffeb28ba31d8d6efd419e70399ef40c5a821bf))


### Chores

* **internal:** codegen related update ([8565b06](https://github.com/anthropics/anthropic-sdk-csharp/commit/8565b06cac5d068ff9ada0b6dd46dcbf26f183f9))
* **internal:** codegen related update ([df7fd3c](https://github.com/anthropics/anthropic-sdk-csharp/commit/df7fd3c77ddbb9f94e0419e6759b24c30e45dffb))
* **readme:** remove beta warning now that we're in GA ([613b5ce](https://github.com/anthropics/anthropic-sdk-csharp/commit/613b5ce8acc3da8fd563941e20d0717f01a2ca5e))

## 0.3.0 (2026-01-06)

Full Changelog: [Foundry-v0.2.0...Foundry-v0.3.0](https://github.com/anthropics/anthropic-sdk-csharp/compare/Foundry-v0.2.0...Foundry-v0.3.0)

### Features

* **client:** add `EnvironmentUrl` ([d593feb](https://github.com/anthropics/anthropic-sdk-csharp/commit/d593feb073c2135e6532212f917a92283f452d97))


### Bug Fixes

* **internal:** test nullability warnings ([df69317](https://github.com/anthropics/anthropic-sdk-csharp/commit/df69317d1af83dc9f596d8262aa9179105106d9b))


### Chores

* **internal:** share csproj properties via `Directory.Build.props` ([df69317](https://github.com/anthropics/anthropic-sdk-csharp/commit/df69317d1af83dc9f596d8262aa9179105106d9b))
* **internal:** use better test examples ([df69317](https://github.com/anthropics/anthropic-sdk-csharp/commit/df69317d1af83dc9f596d8262aa9179105106d9b))

## 0.2.0 (2025-12-10)

Full Changelog: [Foundry-v0.1.0...Foundry-v0.2.0](https://github.com/anthropics/anthropic-sdk-csharp/compare/Foundry-v0.1.0...Foundry-v0.2.0)

### Features

* add Foundry client ([5f87e12](https://github.com/anthropics/anthropic-sdk-csharp/commit/5f87e129a262d8a373e5e10bcca4196cf5db0394))
* **client:** additional methods for positional params ([08c27c6](https://github.com/anthropics/anthropic-sdk-csharp/commit/08c27c6a4cb45b886be44babbb51bf4934add374))
* **client:** additional methods for positional params ([8bc6323](https://github.com/anthropics/anthropic-sdk-csharp/commit/8bc6323c38ce551f995bec5e4b1584460b7f037b))


### Bug Fixes

* **client:** return correct type for foundry#WithOptions ([#18](https://github.com/anthropics/anthropic-sdk-csharp/issues/18)) ([9ff2124](https://github.com/anthropics/anthropic-sdk-csharp/commit/9ff2124a9190269ff4a469b6e8c9f6b895f8d2d2))
* **client:** return correct type for foundry#WithOptions ([#18](https://github.com/anthropics/anthropic-sdk-csharp/issues/18)) ([f814a46](https://github.com/anthropics/anthropic-sdk-csharp/commit/f814a460503abf7fdf7a824b5bf446ef74d60f28))
* **internal:** remove release notes from Foundry README ([afeaa2f](https://github.com/anthropics/anthropic-sdk-csharp/commit/afeaa2f526c3818c244bb351b4dad56a59883395))
* use correct versions ([7c97d7f](https://github.com/anthropics/anthropic-sdk-csharp/commit/7c97d7f19c6937a2dacb666b05b9b9d040d677c7))
* use correct versions ([c78c8db](https://github.com/anthropics/anthropic-sdk-csharp/commit/c78c8db4b6effa6b1438bb879bcafdad2d155808))


### Chores

* fix CI ([#196](https://github.com/anthropics/anthropic-sdk-csharp/issues/196)) ([8dede61](https://github.com/anthropics/anthropic-sdk-csharp/commit/8dede6176cb86e1ae85db9c8d0fae50c595ef964))
* **internal:** add logo to NuGet package ([#181](https://github.com/anthropics/anthropic-sdk-csharp/issues/181)) ([e01f08d](https://github.com/anthropics/anthropic-sdk-csharp/commit/e01f08dbd35f05c3ecc964eb040312b4f7ca6713))
* **internal:** suppress diagnostic for .NET Standard 2.0 ([9ede62d](https://github.com/anthropics/anthropic-sdk-csharp/commit/9ede62de370abcad1fc1a5211700a6c967d360ca))
* **internal:** suppress diagnostic for .NET Standard 2.0 ([1b0714d](https://github.com/anthropics/anthropic-sdk-csharp/commit/1b0714dc78ba2e69ab149d7cf768963379ec73e5))
* sync with release-please ([2f5aa29](https://github.com/anthropics/anthropic-sdk-csharp/commit/2f5aa2992a2d462bb1f547efa09355e4f0b60656))
* sync with release-please ([191236b](https://github.com/anthropics/anthropic-sdk-csharp/commit/191236bf5fb39092a2e2afc062e9cd222b859d2d))

## 0.1.0 (2025-12-01)

Full Changelog: [v0.0.3...v0.1.0](https://github.com/anthropics/anthropic-sdk-csharp/compare/v0.0.3...v0.1.0)

### Features

* add Foundry client ([5f87e12](https://github.com/anthropics/anthropic-sdk-csharp/commit/5f87e129a262d8a373e5e10bcca4196cf5db0394))
* **client:** additional methods for positional params ([08c27c6](https://github.com/anthropics/anthropic-sdk-csharp/commit/08c27c6a4cb45b886be44babbb51bf4934add374))
* **client:** additional methods for positional params ([8bc6323](https://github.com/anthropics/anthropic-sdk-csharp/commit/8bc6323c38ce551f995bec5e4b1584460b7f037b))


### Bug Fixes

* **client:** return correct type for foundry#WithOptions ([#18](https://github.com/anthropics/anthropic-sdk-csharp/issues/18)) ([9ff2124](https://github.com/anthropics/anthropic-sdk-csharp/commit/9ff2124a9190269ff4a469b6e8c9f6b895f8d2d2))
* **client:** return correct type for foundry#WithOptions ([#18](https://github.com/anthropics/anthropic-sdk-csharp/issues/18)) ([f814a46](https://github.com/anthropics/anthropic-sdk-csharp/commit/f814a460503abf7fdf7a824b5bf446ef74d60f28))
* **internal:** remove release notes from Foundry README ([afeaa2f](https://github.com/anthropics/anthropic-sdk-csharp/commit/afeaa2f526c3818c244bb351b4dad56a59883395))
* use correct versions ([7c97d7f](https://github.com/anthropics/anthropic-sdk-csharp/commit/7c97d7f19c6937a2dacb666b05b9b9d040d677c7))
* use correct versions ([c78c8db](https://github.com/anthropics/anthropic-sdk-csharp/commit/c78c8db4b6effa6b1438bb879bcafdad2d155808))


### Chores

* fix CI ([#196](https://github.com/anthropics/anthropic-sdk-csharp/issues/196)) ([98beb5b](https://github.com/anthropics/anthropic-sdk-csharp/commit/98beb5bb6374969c9ccd40ff8553888bcb399fdf))
* **internal:** add logo to NuGet package ([#181](https://github.com/anthropics/anthropic-sdk-csharp/issues/181)) ([e01f08d](https://github.com/anthropics/anthropic-sdk-csharp/commit/e01f08dbd35f05c3ecc964eb040312b4f7ca6713))
* **internal:** suppress diagnostic for .NET Standard 2.0 ([e781b24](https://github.com/anthropics/anthropic-sdk-csharp/commit/e781b24eaffd66d2a42b5994728fa09064b4314e))
* sync with release-please ([6c74dff](https://github.com/anthropics/anthropic-sdk-csharp/commit/6c74dff7c2c11aeac75ccb58f73fa06d9b380912))
* sync with release-please ([c0845ae](https://github.com/anthropics/anthropic-sdk-csharp/commit/c0845ae273c871b27ca9379392432a0bb37dc617))
